# php-lsp

PHP language server (Intelephense) for Claude Code, providing code intelligence and diagnostics.

With the plugin enabled and `intelephense` on your `PATH`, Claude Code can use go-to-definition, find references, hover information, and diagnostics in PHP files.

## Supported Extensions

`.php`

## Installation

Install Intelephense globally via npm:

```bash
npm install -g intelephense
```

Or with Yarn Classic (v1), since Yarn 2 and later removed the `yarn global` command:

```bash
yarn global add intelephense
```
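
After installing, you can confirm that `intelephense` resolves on your `PATH`. The snippet below is a minimal sketch, assuming a bash shell; `check_on_path` is a hypothetical helper, not part of the plugin or Intelephense.

```bash
# Hypothetical helper: print where a command resolves on PATH,
# or print an error and return non-zero if it is missing.
check_on_path() {
  local resolved
  if resolved=$(command -v "$1"); then
    echo "$1 found at $resolved"
  else
    echo "$1 not found on PATH" >&2
    return 1
  fi
}

# Print a hint instead of failing when the server is not found.
check_on_path intelephense || echo "Add your global npm or yarn bin directory to PATH"
```

If the check fails, the global bin directory is probably missing from your `PATH`. On macOS and Linux, npm links global executables into the `bin` folder under the path printed by `npm prefix -g`; with Yarn Classic, `yarn global bin` prints the directory directly.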

## More Information

- [Intelephense Website](https://intelephense.com/)
- [Intelephense on npm](https://www.npmjs.com/package/intelephense)
